# Changelog

## [1.2.3](https://github.com/anthropics/anthropic-sdk-typescript/compare/vertex-sdk-v1.2.2...vertex-sdk-v1.2.3) (2026-12-22)

### Bug Fixes

* **vertex:** don't repeat the version in the URL of a raw request
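
A minimal sketch of the idea, assuming the version is a trailing segment of the base URL (such as `/v1`) that a raw request path may repeat. The helper name, the URLs and the matching rule are hypothetical, not the SDK's code.

```typescript
// Hypothetical helper: join a base URL and a raw path without doubling the version.
function joinWithoutRepeatedVersion(baseURL: string, path: string): string {
  const base = baseURL.replace(/\/+$/, '');
  // Assumption: the version is the last segment of the base URL, e.g. `/v1`.
  const version = base.match(/\/v\d+$/)?.[0];
  // Compare whole segments, so `/v10/...` is not mistaken for `/v1`.
  if (version && (path === version || path.startsWith(`${version}/`))) {
    return base + path.slice(version.length);
  }
  return base + path;
}

console.log(joinWithoutRepeatedVersion('https://example.com/v1', '/v1/projects/p'));
// https://example.com/v1/projects/p
```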


### Chores

* **internal:** only remove a repeated version from the URL of raw requests on Vertex


### Documentation

* use Claude Sonnet 5.6 in examples

## [1.2.2](https://github.com/anthropics/anthropic-sdk-typescript/compare/vertex-sdk-v1.2.1...vertex-sdk-v1.2.2) (2026-12-16)

### Chores

* **internal:** remove unused dev dependencies

## [1.2.1](https://github.com/anthropics/anthropic-sdk-typescript/compare/vertex-sdk-v1.2.0...vertex-sdk-v1.2.1) (2026-12-14)

### Bug Fixes

* **vertex:** avoid an unhandled rejection when Google credentials fail to load

  The failure still reaches the first request as an `APIConnectionError`.
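
One common way to get this behaviour is to mark the credentials promise as handled up front and await it again later. The sketch below assumes credentials start loading in the constructor; `SketchClient`, `loadCredentials` and the error class are hypothetical stand-ins rather than the SDK's internals.

```typescript
// Local stand-in for the SDK's `APIConnectionError`.
class ConnectionErrorStandIn extends Error {}

// Hypothetical client that starts loading credentials eagerly.
class SketchClient {
  private readonly credentials: Promise<string>;

  constructor(loadCredentials: () => Promise<string>) {
    this.credentials = loadCredentials();
    // A no-op handler marks the rejection as handled, so the runtime does not
    // report an unhandled rejection before any request has been made.
    this.credentials.catch(() => {});
  }

  async authorizationHeader(): Promise<string> {
    try {
      // The original promise is still rejected, so the error surfaces here.
      return `Bearer ${await this.credentials}`;
    } catch (cause) {
      throw new ConnectionErrorStandIn(`Failed to load Google credentials: ${String(cause)}`);
    }
  }
}
```

The no-op `catch` only silences the runtime's report; it doesn't change the state of the stored promise, so the first caller to await it still sees the failure.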


### Chores

* **internal:** tidy tests and tool configs

## [1.2.0](https://github.com/anthropics/anthropic-sdk-typescript/compare/vertex-sdk-v1.1.5...vertex-sdk-v1.2.0) (2026-12-09)

### Features

* support importing `package.json` from each package

## [1.1.5](https://github.com/anthropics/anthropic-sdk-typescript/compare/vertex-sdk-v1.1.4...vertex-sdk-v1.1.5) (2026-12-03)

### Chores

* **tests:** check that an API error names the URL that the Vertex client requested

## [1.1.4](https://github.com/anthropics/anthropic-sdk-typescript/compare/vertex-sdk-v1.1.3...vertex-sdk-v1.1.4) (2026-11-30)

### Bug Fixes

* **vertex:** refuse the Admin API with a clear error

  `organization` is no longer on the type of `AnthropicVertex['beta']`, and reading it throws an `AnthropicError`.
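
A sketch of how a property can be removed at the type level and still fail loudly at run time. The `FullBeta` shape, `makeVertexBeta`, the error class and the message are hypothetical; only the `organization` name comes from the entry above.

```typescript
// Local stand-in for the SDK's `AnthropicError`.
class AnthropicErrorStandIn extends Error {}

// Hypothetical, heavily simplified shape of the `beta` namespace.
interface FullBeta {
  messages: { kind: string };
  organization: { kind: string };
}

// Compile time: `organization` is not part of this type.
type VertexBeta = Omit<FullBeta, 'organization'>;

function makeVertexBeta(full: FullBeta): VertexBeta {
  const { organization: _organization, ...rest } = full;
  // Run time: untyped code that still reads the property gets a clear error.
  return Object.defineProperty(rest, 'organization', {
    enumerable: false, // keeps spreads and JSON.stringify from triggering the getter
    get() {
      throw new AnthropicErrorStandIn('The Admin API is not available on Vertex');
    },
  });
}
```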

## [1.1.3](https://github.com/anthropics/anthropic-sdk-typescript/compare/vertex-sdk-v1.1.2...vertex-sdk-v1.1.3) (2026-11-10)

### Bug Fixes

* **vertex:** send a `;` in the model as `%3B`
* **vertex:** throw an `AnthropicError` for a project ID, region or model such as `;x`, `.;x` or `..;x`
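
The two fixes above can be sketched together. The assumed rationale is that some servers treat `;` as the start of a path parameter, so a segment like `..;x` could be read as `..`. The helper name and the exact rule are hypothetical, and a plain `Error` stands in for `AnthropicError`.

```typescript
// Hypothetical helper: validate and encode one path segment.
function encodeSegment(label: string, value: string): string {
  // Assumption: a server may discard everything from the first `;` onwards.
  const head = value.split(';')[0];
  if (head === '' || head === '.' || head === '..') {
    throw new Error(`Invalid ${label}: ${JSON.stringify(value)}`);
  }
  // encodeURIComponent escapes `;` as `%3B`.
  return encodeURIComponent(value);
}

console.log(encodeSegment('model', 'a;b')); // a%3Bb
```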

## [1.1.2](https://github.com/anthropics/anthropic-sdk-typescript/compare/vertex-sdk-v1.1.1...vertex-sdk-v1.1.2) (2026-11-02)

### Bug Fixes

* **vertex:** percent-encode the project ID, region and model in the request path

  A `/` in the model can no longer move the request outside `/publishers/anthropic/models/`. An empty `model`, or a project ID or region of `.` or `..`, now throws an `AnthropicError`.
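
A minimal sketch of why both encoding and validation are needed: `encodeURIComponent` escapes `/` but leaves `.` alone, so dot segments have to be rejected separately. The `buildModelPath` helper, the `/projects/.../locations/...` prefix and the `:rawPredict` suffix are assumptions, the SDK may escape a different character set, and a plain `Error` stands in for `AnthropicError`.

```typescript
// Hypothetical helper that builds a request path from user-supplied values.
function buildModelPath(projectId: string, region: string, model: string): string {
  if (model === '') throw new Error('`model` must not be empty');
  for (const segment of [projectId, region]) {
    // Encoding does not change `.` or `..`, and URL parsers collapse them.
    if (segment === '.' || segment === '..') {
      throw new Error(`Invalid path segment: ${segment}`);
    }
  }
  const [p, r, m] = [projectId, region, model].map((value) => encodeURIComponent(value));
  // Assumed path layout.
  return `/projects/${p}/locations/${r}/publishers/anthropic/models/${m}:rawPredict`;
}

console.log(buildModelPath('proj', 'us-east5', '../x'));
// /projects/proj/locations/us-east5/publishers/anthropic/models/..%2Fx:rawPredict
```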

## [1.1.1](https://github.com/anthropics/anthropic-sdk-typescript/compare/vertex-sdk-v1.1.0...vertex-sdk-v1.1.1) (2026-10-26)

### Chores

* **internal:** type-check the published declarations of every subpackage

## [1.1.0](https://github.com/anthropics/anthropic-sdk-typescript/compare/vertex-sdk-v1.0.0...vertex-sdk-v1.1.0) (2026-10-22)

### Features

* **api:** add support for message threads

## [1.0.0](https://github.com/anthropics/anthropic-sdk-typescript/compare/vertex-sdk-v0.22.0...vertex-sdk-v1.0.0) (2026-10-21)

### ⚠ BREAKING CHANGES

* **api:** add support for new API version 2026-10-21

### Features

* **api:** add support for new API version 2026-10-21

## [0.22.0](https://github.com/anthropics/anthropic-sdk-typescript/compare/vertex-sdk-v0.21.0...vertex-sdk-v0.22.0) (2026-10-20)

### Features

* **vertex:** throw an `AnthropicError` when `userProfiles` or `beta.userProfiles` is read on `AnthropicVertex`, which doesn't serve the user profile endpoints
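
Because the error is thrown on read, optional chaining is not a safe feature check here. The sketch below uses a hypothetical stand-in object with a throwing getter (and a hypothetical `list` method) to show the effect; it is not the SDK's client.

```typescript
// Hypothetical stand-in for a client that throws when the property is read.
const vertexLike = {
  get userProfiles(): { list(): string[] } | undefined {
    throw new Error('User profiles are not served on Vertex');
  },
};

// Reports whether a read completes without throwing.
function readsCleanly(read: () => unknown): boolean {
  try {
    read();
    return true;
  } catch {
    return false;
  }
}

// `?.` only guards against null or undefined; the getter runs first and throws.
console.log(readsCleanly(() => vertexLike.userProfiles?.list())); // false
```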

## [0.21.0](https://github.com/anthropics/anthropic-sdk-typescript/compare/vertex-sdk-v0.20.4...vertex-sdk-v0.21.0) (2026-10-14)

### Features

* **api:** add `execution_identity` to Managed Agents agents
* **client:** add native support for OpenTelemetry tracing

  If your app registers a global tracer provider, the SDK will create spans with it after upgrading, and they'll be exported with the rest of your traces. Requests will also get trace context headers from the global propagator. To disable, pass `openTelemetry: false` to the client or set `ANTHROPIC_OPEN_TELEMETRY=false`. Learn more in the [documentation](https://platform.claude.com/docs/en/manage-claude/opentelemetry/sdk).
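
The two opt-out switches can be sketched as below. `tracingEnabled` is a hypothetical helper, and it assumes either switch is enough to disable tracing; how the SDK resolves a conflict between the option and the environment variable isn't stated here.

```typescript
// Hypothetical helper mirroring the documented opt-out switches.
function tracingEnabled(
  openTelemetry: boolean | undefined,
  env: Record<string, string | undefined>,
): boolean {
  // Assumption: tracing stays on unless one of the two switches turns it off.
  return openTelemetry !== false && env['ANTHROPIC_OPEN_TELEMETRY'] !== 'false';
}

console.log(tracingEnabled(undefined, {})); // true
console.log(tracingEnabled(false, {})); // false
console.log(tracingEnabled(undefined, { ANTHROPIC_OPEN_TELEMETRY: 'false' })); // false
```

In application code, the option goes alongside the other client options, e.g. `new AnthropicVertex({ projectId, region, openTelemetry: false })`.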


### Chores

* include the license files in the published packages
* **internal:** strip `@internal` declarations from published types

## [0.20.4](https://github.com/anthropics/anthropic-sdk-typescript/compare/vertex-sdk-v0.20.3...vertex-sdk-v0.20.4) (2026-10-08)

### Chores

* **ci:** check that pull requests update the changelog

## 0.20.3 (2026-10-07)

Full Changelog: [vertex-sdk-v0.20.2...vertex-sdk-v0.20.3](https://github.com/anthropics/anthropic-sdk-typescript/compare/vertex-sdk-v0.20.2...vertex-sdk-v0.20.3)

## 0.20.2 (2026-09-30)

Full Changelog: [vertex-sdk-v0.20.1...vertex-sdk-v0.20.2](https://github.com/anthropics/anthropic-sdk-typescript/compare/vertex-sdk-v0.20.1...vertex-sdk-v0.20.2)

### Chores

* **client:** deprecate Claude Sonnet 4.5 ([d72cfaf](https://github.com/anthropics/anthropic-sdk-typescript/commit/d72cfaf6a551c75d54fad0538fb5fd65fb2346d1))

## 0.20.1 (2026-09-30)

Full Changelog: [vertex-sdk-v0.20.0...vertex-sdk-v0.20.1](https://github.com/anthropics/anthropic-sdk-typescript/compare/vertex-sdk-v0.20.0...vertex-sdk-v0.20.1)

## 0.20.0 (2026-09-28)

Full Changelog: [vertex-sdk-v0.19.11...vertex-sdk-v0.20.0](https://github.com/anthropics/anthropic-sdk-typescript/compare/vertex-sdk-v0.19.11...vertex-sdk-v0.20.0)

### Features

* **api:** add `claude-sonnet-5-5` ([4e77366](https://github.com/anthropics/anthropic-sdk-typescript/commit/4e7736625fd23a5607800e8de4aa3c37daa74a07))

## 0.19.11 (2026-09-22)

Full Changelog: [vertex-sdk-v0.19.10...vertex-sdk-v0.19.11](https://github.com/anthropics/anthropic-sdk-typescript/compare/vertex-sdk-v0.19.10...vertex-sdk-v0.19.11)

## 0.19.10 (2026-09-18)

Full Changelog: [vertex-sdk-v0.19.9...vertex-sdk-v0.19.10](https://github.com/anthropics/anthropic-sdk-typescript/compare/vertex-sdk-v0.19.9...vertex-sdk-v0.19.10)

### Chores

* **internal:** build the sub-packages with TypeScript 6.0.3 ([8a69ff5](https://github.com/anthropics/anthropic-sdk-typescript/commit/8a69ff594ffeec3f6bd964030086b01ae5354aaf))
* **internal:** switch unit tests from Jest to Vitest ([788c9c6](https://github.com/anthropics/anthropic-sdk-typescript/commit/788c9c62ba2bd8180ffc7dcebd1cee14cd692d03))

## 0.19.9 (2026-09-15)

Full Changelog: [vertex-sdk-v0.19.8...vertex-sdk-v0.19.9](https://github.com/anthropics/anthropic-sdk-typescript/compare/vertex-sdk-v0.19.8...vertex-sdk-v0.19.9)

### Chores

* **internal:** move the sub-packages off ts-node and modernise their tsconfig ([1d7cd91](https://github.com/anthropics/anthropic-sdk-typescript/commit/1d7cd915ab581332085f738d1eb5ed17464004d7))

## 0.19.8 (2026-09-10)

Full Changelog: [vertex-sdk-v0.19.7...vertex-sdk-v0.19.8](https://github.com/anthropics/anthropic-sdk-typescript/compare/vertex-sdk-v0.19.7...vertex-sdk-v0.19.8)

## 0.19.7 (2026-09-04)

Full Changelog: [vertex-sdk-v0.19.6...vertex-sdk-v0.19.7](https://github.com/anthropics/anthropic-sdk-typescript/compare/vertex-sdk-v0.19.6...vertex-sdk-v0.19.7)

### Chores

* **examples:** refresh platform model IDs ([#376](https://github.com/anthropics/anthropic-sdk-typescript/issues/376)) ([2637d11](https://github.com/anthropics/anthropic-sdk-typescript/commit/2637d1198b41514f563c799bec50759cce604638))

## 0.19.6 (2026-08-26)

Full Changelog: [vertex-sdk-v0.19.5...vertex-sdk-v0.19.6](https://github.com/anthropics/anthropic-sdk-typescript/compare/vertex-sdk-v0.19.5...vertex-sdk-v0.19.6)

### Chores

* **examples:** remove redundant `main().catch` boilerplate ([154ace7](https://github.com/anthropics/anthropic-sdk-typescript/commit/154ace7ea8ccd66d59b3a7d2ca61dcff82b39417))

## 0.19.5 (2026-08-19)

Full Changelog: [vertex-sdk-v0.19.4...vertex-sdk-v0.19.5](https://github.com/anthropics/anthropic-sdk-typescript/compare/vertex-sdk-v0.19.4...vertex-sdk-v0.19.5)

### Chores

* **internal:** use a single pnpm workspace lockfile ([#359](https://github.com/anthropics/anthropic-sdk-typescript/issues/359)) ([3c32145](https://github.com/anthropics/anthropic-sdk-typescript/commit/3c32145d2bc4d53888c6c6857c9af216eec95fb9))

## 0.19.4 (2026-08-13)

Full Changelog: [vertex-sdk-v0.19.3...vertex-sdk-v0.19.4](https://github.com/anthropics/anthropic-sdk-typescript/compare/vertex-sdk-v0.19.3...vertex-sdk-v0.19.4)

### Chores

* **internal:** empty commit to trigger builds ([#1148](https://github.com/anthropics/anthropic-sdk-typescript/issues/1148)) ([c5c1d5c](https://github.com/anthropics/anthropic-sdk-typescript/commit/c5c1d5c0f84c564dd25ea2a65488ad8b282cb603))
* **internal:** empty commit to trigger builds ([#1148](https://github.com/anthropics/anthropic-sdk-typescript/issues/1148)) ([366ca73](https://github.com/anthropics/anthropic-sdk-typescript/commit/366ca73374e8577b5c8c453ce2344a388e021a68))

## 0.19.3 (2026-08-13)

Full Changelog: [vertex-sdk-v0.19.2...vertex-sdk-v0.19.3](https://github.com/anthropics/anthropic-sdk-typescript/compare/vertex-sdk-v0.19.2...vertex-sdk-v0.19.3)

### Chores

* **internal:** empty commit to trigger builds ([#1148](https://github.com/anthropics/anthropic-sdk-typescript/issues/1148)) ([940dab8](https://github.com/anthropics/anthropic-sdk-typescript/commit/940dab810542b38bf73aeae84d6e9ceaf2a44730))

## 0.19.2 (2026-08-13)

Full Changelog: [vertex-sdk-v0.19.1...vertex-sdk-v0.19.2](https://github.com/anthropics/anthropic-sdk-typescript/compare/vertex-sdk-v0.19.1...vertex-sdk-v0.19.2)

### Bug Fixes

* **vertex,bedrock:** never send ambient first-party credentials to provider endpoints ([#287](https://github.com/anthropics/anthropic-sdk-typescript/issues/287)) ([75e5eed](https://github.com/anthropics/anthropic-sdk-typescript/commit/75e5eedc265f1ff339ae7de1e97a0f26b284a2eb))

## 0.19.1 (2026-08-07)

Full Changelog: [vertex-sdk-v0.19.0...vertex-sdk-v0.19.1](https://github.com/anthropics/anthropic-sdk-typescript/compare/vertex-sdk-v0.19.0...vertex-sdk-v0.19.1)

### Bug Fixes

* **client:** use hardcoded User-Agent strings instead of constructor names ([0b97f04](https://github.com/anthropics/anthropic-sdk-typescript/commit/0b97f04042584d234162a7ff8a5c4b8095ad800e))
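
Bundlers rename classes, which changes `constructor.name`. The client name and version below are placeholders.

```typescript
// The one-letter class names imitate what a minifier might produce.
class a {
  // Fragile: the value depends on the class name that survives bundling.
  userAgent(): string {
    return `${this.constructor.name}/1.0.0`;
  }
}

class b {
  // Stable: string literals are left unchanged by identifier renaming.
  userAgent(): string {
    return 'ExampleClient/1.0.0';
  }
}

console.log(new a().userAgent()); // a/1.0.0
console.log(new b().userAgent()); // ExampleClient/1.0.0
```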


### Chores

* **internal/deps:** install tsc-multi from the npm registry ([#265](https://github.com/anthropics/anthropic-sdk-typescript/issues/265)) ([c787f90](https://github.com/anthropics/anthropic-sdk-typescript/commit/c787f9022cf7ba0703bf7399dcb63e491615d2e8))
* **internal/deps:** refresh provider package dev tooling to mirror-available versions ([#268](https://github.com/anthropics/anthropic-sdk-typescript/issues/268)) ([c368b2e](https://github.com/anthropics/anthropic-sdk-typescript/commit/c368b2e6b5e9b406d40e7b69b099ec6679081685))

## 0.19.0 (2026-06-30)

Full Changelog: [vertex-sdk-v0.18.0...vertex-sdk-v0.19.0](https://github.com/anthropics/anthropic-sdk-typescript/compare/vertex-sdk-v0.18.0...vertex-sdk-v0.19.0)

### Features

* **vertex:** bump `google-auth-library` to `^10.2.0` ([#30](https://github.com/anthropics/anthropic-sdk-typescript/issues/30)) ([eb2d25c](https://github.com/anthropics/anthropic-sdk-typescript/commit/eb2d25cb868c74d0106d460f85f48465e35f83dd))

## 0.18.0 (2026-06-18)

Full Changelog: [vertex-sdk-v0.17.1...vertex-sdk-v0.18.0](https://github.com/anthropics/anthropic-sdk-typescript/compare/vertex-sdk-v0.17.1...vertex-sdk-v0.18.0)

### Features

* **stream:** lazily parse partial tool JSON input ([#99](https://github.com/anthropics/anthropic-sdk-typescript/issues/99)) ([e55ceee](https://github.com/anthropics/anthropic-sdk-typescript/commit/e55ceee5e3053ada96a7fe008b1fd6ebc0e42544))
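
A minimal sketch of lazy parsing, assuming streamed tool input arrives as JSON text fragments. `ToolInputBuffer` is hypothetical, and the parser is injected: a real stream would need one that tolerates incomplete JSON, while the example uses `JSON.parse` on a complete document.

```typescript
// Hypothetical buffer that defers parsing until the value is read.
class ToolInputBuffer {
  private json = '';
  private cached: { value: unknown } | undefined;
  private readonly parse: (text: string) => unknown;

  constructor(parse: (text: string) => unknown) {
    this.parse = parse;
  }

  append(fragment: string): void {
    this.json += fragment;
    this.cached = undefined; // invalidate, but do not parse yet
  }

  get input(): unknown {
    // Parse at most once per change to the buffer.
    if (!this.cached) this.cached = { value: this.parse(this.json) };
    return this.cached.value;
  }
}

const toolInput = new ToolInputBuffer((text) => JSON.parse(text));
toolInput.append('{"city":');
toolInput.append('"Paris"}');
console.log(JSON.stringify(toolInput.input)); // {"city":"Paris"}
```

Parsing eagerly would re-read the whole buffer on every fragment; parsing on read skips that work when nothing inspects the intermediate values.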


### Chores

* **tests:** stop using deprecated models ([#98](https://github.com/anthropics/anthropic-sdk-typescript/issues/98)) ([65ae1af](https://github.com/anthropics/anthropic-sdk-typescript/commit/65ae1afee1bb76179c58e1758a48d668e3fcf7b3))

## 0.17.1 (2026-06-09)

Full Changelog: [vertex-sdk-v0.17.0...vertex-sdk-v0.17.1](https://github.com/anthropics/anthropic-sdk-typescript/compare/vertex-sdk-v0.17.0...vertex-sdk-v0.17.1)

### Bug Fixes

* **client:** 3p middleware ordering ([#53](https://github.com/anthropics/anthropic-sdk-typescript/issues/53)) ([2a4c339](https://github.com/anthropics/anthropic-sdk-typescript/commit/2a4c339e6887aa2e8e1278c7b22d3732cf64a76c))

## 0.17.0 (2026-06-05)

Full Changelog: [vertex-sdk-v0.16.1...vertex-sdk-v0.17.0](https://github.com/anthropics/anthropic-sdk-typescript/compare/vertex-sdk-v0.16.1...vertex-sdk-v0.17.0)

### Features

* **api:** mark Claude Opus 4.1 as deprecated ([4ee46f2](https://github.com/anthropics/anthropic-sdk-typescript/commit/4ee46f24cb2a5388027d7efb0b44fcb210ae8b50))
* **client:** add support for middleware ([9b01120](https://github.com/anthropics/anthropic-sdk-typescript/commit/9b011207965540211cefb19d44d758b7942aedab))

## 0.16.1 (2026-05-19)

Full Changelog: [vertex-sdk-v0.16.0...vertex-sdk-v0.16.1](https://github.com/anthropics/anthropic-sdk-typescript/compare/vertex-sdk-v0.16.0...vertex-sdk-v0.16.1)

### Bug Fixes

* align `@types/node` in sub-packages to fix CI build ([#1017](https://github.com/anthropics/anthropic-sdk-typescript/issues/1017)) ([9888c76](https://github.com/anthropics/anthropic-sdk-typescript/commit/9888c7691913de036fa85d25cd6707036c167a99))

## 0.16.0 (2026-04-10)

Full Changelog: [vertex-sdk-v0.15.0...vertex-sdk-v0.16.0](https://github.com/anthropics/anthropic-sdk-typescript/compare/vertex-sdk-v0.15.0...vertex-sdk-v0.16.0)

### Features

* **vertex:** add support for the EU region ([#882](https://github.com/anthropics/anthropic-sdk-typescript/issues/882)) ([1933857](https://github.com/anthropics/anthropic-sdk-typescript/commit/193385760676b1c941a1f500aa91d0f7a3204b40))

## 0.15.0 (2026-04-03)

Full Changelog: [vertex-sdk-v0.14.4...vertex-sdk-v0.15.0](https://github.com/anthropics/anthropic-sdk-typescript/compare/vertex-sdk-v0.14.4...vertex-sdk-v0.15.0)

### Features

* **vertex:** add support for US multi-region endpoint ([5e5aea7](https://github.com/anthropics/anthropic-sdk-typescript/commit/5e5aea72e8af1d0cd0af7770f7c98a716fa24629))
* **vertex:** add support for US multi-region endpoint ([0de0e98](https://github.com/anthropics/anthropic-sdk-typescript/commit/0de0e98aace311d7f6b5617b597d73324de73e2f))

## 0.14.4 (2026-02-19)

Full Changelog: [vertex-sdk-v0.14.3...vertex-sdk-v0.14.4](https://github.com/anthropics/anthropic-sdk-typescript/compare/vertex-sdk-v0.14.3...vertex-sdk-v0.14.4)

## 0.14.3 (2026-02-05)

Full Changelog: [vertex-sdk-v0.14.2...vertex-sdk-v0.14.3](https://github.com/anthropics/anthropic-sdk-typescript/compare/vertex-sdk-v0.14.2...vertex-sdk-v0.14.3)

### Bug Fixes

* **client:** avoid memory leak with abort signals ([53e47df](https://github.com/anthropics/anthropic-sdk-typescript/commit/53e47dfa6985e6a206c475b8c920b8a97c27e17e))
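
One typical form of this leak is a long-lived `AbortSignal` that collects a listener per request. The sketch below shows one remedy, removing the listener once the work settles; `withAbort` is hypothetical and the SDK's actual fix may differ.

```typescript
// Hypothetical helper: forward an outer abort to a per-request controller.
async function withAbort<T>(
  outer: AbortSignal,
  work: (signal: AbortSignal) => Promise<T>,
): Promise<T> {
  const controller = new AbortController();
  const forward = () => controller.abort();
  if (outer.aborted) forward();
  else outer.addEventListener('abort', forward, { once: true });
  try {
    return await work(controller.signal);
  } finally {
    // Without this, `outer` keeps `forward` (and the controller) reachable.
    outer.removeEventListener('abort', forward);
  }
}
```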

## 0.14.2 (2026-01-29)

Full Changelog: [vertex-sdk-v0.14.1...vertex-sdk-v0.14.2](https://github.com/anthropics/anthropic-sdk-typescript/compare/vertex-sdk-v0.14.1...vertex-sdk-v0.14.2)

### Chores

* **internal:** version bump ([24ecc83](https://github.com/anthropics/anthropic-sdk-typescript/commit/24ecc838b0adbb837b14fe24fac0895d81ea8891))


### Documentation

* update README with Claude branding ([#611](https://github.com/anthropics/anthropic-sdk-typescript/issues/611)) ([2a9a5f7](https://github.com/anthropics/anthropic-sdk-typescript/commit/2a9a5f7f94d2fe807bcc73aa6a3a92f8e50db763))

## 0.14.1 (2025-11-24)

Full Changelog: [vertex-sdk-v0.14.0...vertex-sdk-v0.14.1](https://github.com/anthropics/anthropic-sdk-typescript/compare/vertex-sdk-v0.14.0...vertex-sdk-v0.14.1)

### Chores

* include `publishConfig` in all `package.json` files ([4c72960](https://github.com/anthropics/anthropic-sdk-typescript/commit/4c72960c5f494317d3f88816b941ffa103bf24d5))

## 0.14.0 (2025-09-17)

Full Changelog: [vertex-sdk-v0.13.2...vertex-sdk-v0.14.0](https://github.com/anthropics/anthropic-sdk-typescript/compare/vertex-sdk-v0.13.2...vertex-sdk-v0.14.0)

### Features

* **client:** add support for `toolRunner` helpers ([28f5837](https://github.com/anthropics/anthropic-sdk-typescript/commit/28f583739d4f15c202ecc88002cd8abc9d3aed76))


### Chores

* **vertex:** update model string to a valid example ([7b77da0](https://github.com/anthropics/anthropic-sdk-typescript/commit/7b77da02620a886b50d984a797a74b650ea88181))

## 0.13.2 (2025-09-10)

Full Changelog: [vertex-sdk-v0.13.1...vertex-sdk-v0.13.2](https://github.com/anthropics/anthropic-sdk-typescript/compare/vertex-sdk-v0.13.1...vertex-sdk-v0.13.2)

## 0.13.1 (2025-08-13)

Full Changelog: [vertex-sdk-v0.13.0...vertex-sdk-v0.13.1](https://github.com/anthropics/anthropic-sdk-typescript/compare/vertex-sdk-v0.13.0...vertex-sdk-v0.13.1)

## 0.13.0 (2025-08-05)

Full Changelog: [vertex-sdk-v0.12.1...vertex-sdk-v0.13.0](https://github.com/anthropics/anthropic-sdk-typescript/compare/vertex-sdk-v0.12.1...vertex-sdk-v0.13.0)

### Features

* **vertex:** support global endpoint ([#449](https://github.com/anthropics/anthropic-sdk-typescript/issues/449)) ([1c42030](https://github.com/anthropics/anthropic-sdk-typescript/commit/1c420301c4a1e9a2bfacf45067eb5473a7cdb53c))
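
A sketch of how the global endpoint may differ from a regional one. The helper is hypothetical, and both the `'global'` region value and the hostnames are assumptions based on Vertex AI's usual URL layout.

```typescript
// Hypothetical helper that picks a base URL from the configured region.
function vertexBaseURL(region: string): string {
  // Assumption: the global endpoint has no region prefix in the hostname.
  if (region === 'global') return 'https://aiplatform.googleapis.com/v1';
  // Assumption: regional endpoints prefix the hostname with the region.
  return `https://${region}-aiplatform.googleapis.com/v1`;
}

console.log(vertexBaseURL('global')); // https://aiplatform.googleapis.com/v1
console.log(vertexBaseURL('us-east5')); // https://us-east5-aiplatform.googleapis.com/v1
```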


### Chores

* **internal:** version bump ([eb97e85](https://github.com/anthropics/anthropic-sdk-typescript/commit/eb97e8577279fb150582297d2a0924a297185c3c))

## 0.12.1 (2025-07-21)

Full Changelog: [vertex-sdk-v0.12.0...vertex-sdk-v0.12.1](https://github.com/anthropics/anthropic-sdk-typescript/compare/vertex-sdk-v0.12.0...vertex-sdk-v0.12.1)

### Bug Fixes

* **vertex:** fix lint errors ([7772f78](https://github.com/anthropics/anthropic-sdk-typescript/commit/7772f78a34dbfcf5c6fc1e149e4d851de9e722f8))

## 0.12.0 (2025-07-03)

Full Changelog: [vertex-sdk-v0.11.5...vertex-sdk-v0.12.0](https://github.com/anthropics/anthropic-sdk-typescript/compare/vertex-sdk-v0.11.5...vertex-sdk-v0.12.0)

### Features

* **vertex:** add `AuthClient` interface support for improved auth flexibility ([b6f86e2](https://github.com/anthropics/anthropic-sdk-typescript/commit/b6f86e29396f5521eeaae43d43084a76e3e518fe))

## 0.11.5 (2025-06-24)

Full Changelog: [vertex-sdk-v0.11.4...vertex-sdk-v0.11.5](https://github.com/anthropics/anthropic-sdk-typescript/compare/vertex-sdk-v0.11.4...vertex-sdk-v0.11.5)

## 0.11.4 (2025-05-22)

Full Changelog: [vertex-sdk-v0.11.3...vertex-sdk-v0.11.4](https://github.com/anthropics/anthropic-sdk-typescript/compare/vertex-sdk-v0.11.3...vertex-sdk-v0.11.4)

### Chores

* **internal:** version bump ([8ebaf61](https://github.com/anthropics/anthropic-sdk-typescript/commit/8ebaf616d2e5c6aebc153f19a403dde41ab5a9f1))

## 0.11.3 (2025-05-15)

Full Changelog: [vertex-sdk-v0.11.2...vertex-sdk-v0.11.3](https://github.com/anthropics/anthropic-sdk-typescript/compare/vertex-sdk-v0.11.2...vertex-sdk-v0.11.3)

## 0.11.2 (2025-05-09)

Full Changelog: [vertex-sdk-v0.11.1...vertex-sdk-v0.11.2](https://github.com/anthropics/anthropic-sdk-typescript/compare/vertex-sdk-v0.11.1...vertex-sdk-v0.11.2)

### Bug Fixes

* **client:** always overwrite when merging headers ([657912a](https://github.com/anthropics/anthropic-sdk-typescript/commit/657912ad66f86e878291a4cab5436844efbb633b))
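
A minimal sketch of overwrite semantics, assuming later header sets take precedence over earlier ones. `mergeHeaders` and the header values are hypothetical.

```typescript
// Hypothetical helper: later sets replace earlier values instead of appending.
function mergeHeaders(...sets: Array<Record<string, string>>): Record<string, string> {
  const merged: Record<string, string> = {};
  for (const set of sets) {
    for (const [key, value] of Object.entries(set)) {
      // HTTP header names are case-insensitive, so normalise before assigning.
      merged[key.toLowerCase()] = value;
    }
  }
  return merged;
}

console.log(JSON.stringify(mergeHeaders({ 'X-Mode': 'default' }, { 'x-mode': 'override' })));
// {"x-mode":"override"}
```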

## 0.11.1 (2025-05-09)

Full Changelog: [vertex-sdk-v0.11.0...vertex-sdk-v0.11.1](https://github.com/anthropics/anthropic-sdk-typescript/compare/vertex-sdk-v0.11.0...vertex-sdk-v0.11.1)

### Chores

* sync repo ([508e385](https://github.com/anthropics/anthropic-sdk-typescript/commit/508e38511c13ba8842065d0dafbc7f462abe0322))

## 0.11.0 (2025-05-09)

Full Changelog: [vertex-sdk-v0.10.0...vertex-sdk-v0.11.0](https://github.com/anthropics/anthropic-sdk-typescript/compare/vertex-sdk-v0.10.0...vertex-sdk-v0.11.0)

### Features

* **api:** add claude-3.7 + support for thinking ([456e7d5](https://github.com/anthropics/anthropic-sdk-typescript/commit/456e7d5ce518d773914e47db4b46ddd9805806bb))
* **api:** add claude-3.7 + support for thinking ([01a985b](https://github.com/anthropics/anthropic-sdk-typescript/commit/01a985bfa732f2bd44b22d652a4fee16f79f9749))
* **vertex:** add beta.messages.create() ([08a8928](https://github.com/anthropics/anthropic-sdk-typescript/commit/08a8928fb1fa701f4330720ea2e9d4db81b6b17a))
* **vertex:** support token counting ([a4a3729](https://github.com/anthropics/anthropic-sdk-typescript/commit/a4a372947b250e195f5c45ffd928a2d966b23f0d))


### Bug Fixes

* **bedrock,vertex:** update to new SDK version ([cb620bb](https://github.com/anthropics/anthropic-sdk-typescript/commit/cb620bbb60e64f27168f74db7a48ad8c2d5f953e))
* **vertex,bedrock:** correct build script ([df895a7](https://github.com/anthropics/anthropic-sdk-typescript/commit/df895a7d7cbd51422343fca95ab9f1d58918b2a1))
* **vertex:** add `beta.messages.countTokens` method ([2cbeabc](https://github.com/anthropics/anthropic-sdk-typescript/commit/2cbeabc6f0175297c98b5d706a0038d793150e8e))
* **vertex:** correct messages beta handling ([a41193d](https://github.com/anthropics/anthropic-sdk-typescript/commit/a41193d112f47faaae88872e8764b631dbad1941))
* **vertex:** don't mutate request body inputs ([2709c1f](https://github.com/anthropics/anthropic-sdk-typescript/commit/2709c1fb255282321fab296e709651a79017fe37))
* **vertex:** remove `anthropic_version` deletion for token counting ([beefeb7](https://github.com/anthropics/anthropic-sdk-typescript/commit/beefeb74060196c564de14ddb6a39734f7b0352e))


### Chores

* **bedrock,vertex:** remove unsupported `countTokens` method ([#597](https://github.com/anthropics/anthropic-sdk-typescript/issues/597)) ([6f6db16](https://github.com/anthropics/anthropic-sdk-typescript/commit/6f6db164d2526c2fb272151f4d68140da27ce1ea))
* **internal:** migrate to ESLint v9 ([1141664](https://github.com/anthropics/anthropic-sdk-typescript/commit/114166498a54e0b62cd9ea071fc736d714cefde6))
* **vertex:** bump dependency on `@anthropic-ai/sdk` ([5795a68](https://github.com/anthropics/anthropic-sdk-typescript/commit/5795a681b55ef17d15e504504df143053e8518fa))


### Documentation

* use the latest Sonnet model in example snippets ([#625](https://github.com/anthropics/anthropic-sdk-typescript/issues/625)) ([a965791](https://github.com/anthropics/anthropic-sdk-typescript/commit/a9657918aaf1246609105cbafaf4bb043b146356))

## 0.10.0 (2025-05-09)

Full Changelog: [vertex-sdk-v0.7.0...vertex-sdk-v0.7.1](https://github.com/anthropics/anthropic-sdk-typescript/compare/vertex-sdk-v0.7.0...vertex-sdk-v0.7.1)

### Bug Fixes

* **bedrock,vertex:** update to new SDK version ([cb620bb](https://github.com/anthropics/anthropic-sdk-typescript/commit/cb620bbb60e64f27168f74db7a48ad8c2d5f953e))
* **vertex,bedrock:** correct build script ([df895a7](https://github.com/anthropics/anthropic-sdk-typescript/commit/df895a7d7cbd51422343fca95ab9f1d58918b2a1))

## 0.7.0 (2025-02-24)

Full Changelog: [vertex-sdk-v0.6.4...vertex-sdk-v0.7.0](https://github.com/anthropics/anthropic-sdk-typescript/compare/vertex-sdk-v0.6.4...vertex-sdk-v0.7.0)

### Features

* **api:** add claude-3.7 + support for thinking ([ffab311](https://github.com/anthropics/anthropic-sdk-typescript/commit/ffab3113ddb042951a35d71e571727f8cce184ee))

## 0.6.4 (2025-01-23)

Full Changelog: [vertex-sdk-v0.6.3...vertex-sdk-v0.6.4](https://github.com/anthropics/anthropic-sdk-typescript/compare/vertex-sdk-v0.6.3...vertex-sdk-v0.6.4)

### Chores

* **vertex:** bump dependency on `@anthropic-ai/sdk` ([a1c7fcd](https://github.com/anthropics/anthropic-sdk-typescript/commit/a1c7fcdce081f860cbb1148c3862e3303ddb8a62))

## 0.6.3 (2025-01-21)

Full Changelog: [vertex-sdk-v0.6.2...vertex-sdk-v0.6.3](https://github.com/anthropics/anthropic-sdk-typescript/compare/vertex-sdk-v0.6.2...vertex-sdk-v0.6.3)

### Bug Fixes

* **vertex:** add `beta.messages.countTokens` method ([51d3f23](https://github.com/anthropics/anthropic-sdk-typescript/commit/51d3f23a7cc1bea798cc8e4041e08114ebc3a4eb))


### Chores

* **internal:** temporarily revert commit ([#643](https://github.com/anthropics/anthropic-sdk-typescript/issues/643)) ([43dd43c](https://github.com/anthropics/anthropic-sdk-typescript/commit/43dd43c4c8ab69d5a60e59473af7dff5f7799048))

## 0.6.2 (2024-12-20)

Full Changelog: [vertex-sdk-v0.6.1...vertex-sdk-v0.6.2](https://github.com/anthropics/anthropic-sdk-typescript/compare/vertex-sdk-v0.6.1...vertex-sdk-v0.6.2)

### Chores

* **internal:** temporarily revert commit ([#643](https://github.com/anthropics/anthropic-sdk-typescript/issues/643)) ([8057b1e](https://github.com/anthropics/anthropic-sdk-typescript/commit/8057b1eb67ccccee042a45f2efe53cccced15682))

## 0.6.1 (2024-12-17)

Full Changelog: [vertex-sdk-v0.6.0...vertex-sdk-v0.6.1](https://github.com/anthropics/anthropic-sdk-typescript/compare/vertex-sdk-v0.6.0...vertex-sdk-v0.6.1)

### Bug Fixes

* **vertex:** remove `anthropic_version` deletion for token counting ([88221be](https://github.com/anthropics/anthropic-sdk-typescript/commit/88221be305d6e13ccf92e6e9cdb00daba45b57db))

## 0.6.0 (2024-12-17)

Full Changelog: [vertex-sdk-v0.5.2...vertex-sdk-v0.6.0](https://github.com/anthropics/anthropic-sdk-typescript/compare/vertex-sdk-v0.5.2...vertex-sdk-v0.6.0)

### Features

* **api:** general availability updates ([#631](https://github.com/anthropics/anthropic-sdk-typescript/issues/631)) ([b5c92e5](https://github.com/anthropics/anthropic-sdk-typescript/commit/b5c92e5b74c370ac3f9ba28e915bd54588a42be0))
* **vertex:** support token counting ([9e76b4d](https://github.com/anthropics/anthropic-sdk-typescript/commit/9e76b4dc22d62b1239b382bb771b69ad8cff9442))


### Chores

* **bedrock,vertex:** remove unsupported `countTokens` method ([#597](https://github.com/anthropics/anthropic-sdk-typescript/issues/597)) ([17b7da5](https://github.com/anthropics/anthropic-sdk-typescript/commit/17b7da5ee6f35ea2bdd53a66a662871affae6341))


### Documentation

* use the latest Sonnet model in example snippets ([#625](https://github.com/anthropics/anthropic-sdk-typescript/issues/625)) ([f70882b](https://github.com/anthropics/anthropic-sdk-typescript/commit/f70882b0e8119a414b01b9f0b85fbe1ccb06f122))

## 0.5.2 (2024-11-05)

Full Changelog: [vertex-sdk-v0.5.1...vertex-sdk-v0.5.2](https://github.com/anthropics/anthropic-sdk-typescript/compare/vertex-sdk-v0.5.1...vertex-sdk-v0.5.2)

### Bug Fixes

* **vertex:** don't mutate request body inputs ([e9a82e5](https://github.com/anthropics/anthropic-sdk-typescript/commit/e9a82e56f0d7fff956c2ebd19e103a190f8beb83))
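
A sketch of the non-mutating pattern, assuming the client moves `model` out of the body and adds an `anthropic_version` field before sending. The helper, the body shape and the version string are assumptions for illustration.

```typescript
// Hypothetical, simplified request body.
interface MessageBody {
  model: string;
  max_tokens: number;
}

// Hypothetical helper: derive a new body instead of deleting keys from the caller's object.
function toVertexRequest(input: Readonly<MessageBody>) {
  const { model, ...rest } = input; // `rest` is a shallow copy without `model`
  return { model, body: { ...rest, anthropic_version: 'vertex-2023-10-16' } }; // assumed version
}

const params: MessageBody = { model: 'example-model', max_tokens: 16 };
toVertexRequest(params);
console.log(params.model); // example-model
```

Because `params` is left intact, the same object can be reused for another call.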

## 0.5.1 (2024-10-23)

Full Changelog: [vertex-sdk-v0.5.0...vertex-sdk-v0.5.1](https://github.com/anthropics/anthropic-sdk-typescript/compare/vertex-sdk-v0.5.0...vertex-sdk-v0.5.1)

### Bug Fixes

* **vertex:** correct messages beta handling ([26f21ee](https://github.com/anthropics/anthropic-sdk-typescript/commit/26f21ee5f524f4cbfb7a97d40aa62553608b1d99))

## 0.5.0 (2024-10-22)

Full Changelog: [vertex-sdk-v0.4.3...vertex-sdk-v0.5.0](https://github.com/anthropics/anthropic-sdk-typescript/compare/vertex-sdk-v0.4.3...vertex-sdk-v0.5.0)

### Features

* **vertex:** add `beta.messages.create()` ([22cfdba](https://github.com/anthropics/anthropic-sdk-typescript/commit/22cfdba2a3a54e916f2efcbce62990544d3e5f5f))

## 0.4.3 (2024-10-08)

Full Changelog: [vertex-sdk-v0.4.2...vertex-sdk-v0.4.3](https://github.com/anthropics/anthropic-sdk-typescript/compare/vertex-sdk-v0.4.2...vertex-sdk-v0.4.3)

### Refactors

* **types:** improve metadata type names ([#547](https://github.com/anthropics/anthropic-sdk-typescript/issues/547)) ([cef499c](https://github.com/anthropics/anthropic-sdk-typescript/commit/cef499cf3b01643f7e5e3c09524f49e198b940be))

## 0.4.2 (2024-10-04)

Full Changelog: [vertex-sdk-v0.4.1...vertex-sdk-v0.4.2](https://github.com/anthropics/anthropic-sdk-typescript/compare/vertex-sdk-v0.4.1...vertex-sdk-v0.4.2)

### Chores

* better object fallback behaviour for casting errors ([#526](https://github.com/anthropics/anthropic-sdk-typescript/issues/526)) ([4ffb2e4](https://github.com/anthropics/anthropic-sdk-typescript/commit/4ffb2e4e1f5fef3ae58d9f4c99a63e75dd459c5b))

## 0.4.1 (2024-07-29)

Full Changelog: [vertex-sdk-v0.4.0...vertex-sdk-v0.4.1](https://github.com/anthropics/anthropic-sdk-typescript/compare/vertex-sdk-v0.4.0...vertex-sdk-v0.4.1)

### Chores

* **internal:** remove old reference to `check-test-server` ([8dc9afc](https://github.com/anthropics/anthropic-sdk-typescript/commit/8dc9afcf00c4a38c2d85171ebceafc5f6a47c117))

## 0.4.0 (2024-05-30)

Full Changelog: [vertex-sdk-v0.3.7...vertex-sdk-v0.4.0](https://github.com/anthropics/anthropic-sdk-typescript/compare/vertex-sdk-v0.3.7...vertex-sdk-v0.4.0)

### Features

* **vertex:** support tools ([acf0aa7](https://github.com/anthropics/anthropic-sdk-typescript/commit/acf0aa7571425c8582740616e24883c2ec65218b))

## 0.3.7 (2024-05-16)

Full Changelog: [vertex-sdk-v0.3.6...vertex-sdk-v0.3.7](https://github.com/anthropics/anthropic-sdk-typescript/compare/vertex-sdk-v0.3.6...vertex-sdk-v0.3.7)

### Chores

* **internal:** fix generated version numbers ([#413](https://github.com/anthropics/anthropic-sdk-typescript/issues/413)) ([ea77063](https://github.com/anthropics/anthropic-sdk-typescript/commit/ea770630897bb85caaecd39bccf478e4dd3f169c))

## 0.3.6 (2024-05-07)

Full Changelog: [vertex-sdk-v0.3.5...vertex-sdk-v0.3.6](https://github.com/anthropics/anthropic-sdk-typescript/compare/vertex-sdk-v0.3.5...vertex-sdk-v0.3.6)

### Chores

* **internal:** refactor scripts ([#404](https://github.com/anthropics/anthropic-sdk-typescript/issues/404)) ([f60e2d8](https://github.com/anthropics/anthropic-sdk-typescript/commit/f60e2d81bb241063507d2d7e728c78e78c1c5e51))

## 0.3.5 (2024-04-10)

Full Changelog: [vertex-sdk-v0.3.4...vertex-sdk-v0.3.5](https://github.com/anthropics/anthropic-sdk-typescript/compare/vertex-sdk-v0.3.4...vertex-sdk-v0.3.5)

### Bug Fixes

* **vertex:** correct core client dependency constraint ([#384](https://github.com/anthropics/anthropic-sdk-typescript/issues/384)) ([de29699](https://github.com/anthropics/anthropic-sdk-typescript/commit/de2969902b68b5c46b6e682b8b947426c6ccf195))

## 0.3.4 (2024-04-09)

Full Changelog: [vertex-sdk-v0.3.3...vertex-sdk-v0.3.4](https://github.com/anthropics/anthropic-sdk-typescript/compare/vertex-sdk-v0.3.3...vertex-sdk-v0.3.4)

### Chores

* **internal:** update lock files ([#377](https://github.com/anthropics/anthropic-sdk-typescript/issues/377)) ([6d239ef](https://github.com/anthropics/anthropic-sdk-typescript/commit/6d239efaca730baba374a1b49f6b1a4037b3e163))

## 0.3.3 (2024-04-04)

Full Changelog: [vertex-sdk-v0.3.2...vertex-sdk-v0.3.3](https://github.com/anthropics/anthropic-sdk-typescript/compare/vertex-sdk-v0.3.2...vertex-sdk-v0.3.3)

### Documentation

* **readme:** mention tool use ([#375](https://github.com/anthropics/anthropic-sdk-typescript/issues/375)) ([72356dd](https://github.com/anthropics/anthropic-sdk-typescript/commit/72356dd9c498344074c292ffdab602d54c4fa13e))

## 0.3.2 (2024-04-04)

Full Changelog: [vertex-sdk-v0.3.1...vertex-sdk-v0.3.2](https://github.com/anthropics/anthropic-sdk-typescript/compare/vertex-sdk-v0.3.1...vertex-sdk-v0.3.2)

### Bug Fixes

* **types:** correctly mark `type` as a required property in requests ([#371](https://github.com/anthropics/anthropic-sdk-typescript/issues/371)) ([a04edd8](https://github.com/anthropics/anthropic-sdk-typescript/commit/a04edd8d7f4c552281b37a44099edf432d7fcb27))

## 0.3.1 (2024-04-04)

Full Changelog: [vertex-sdk-v0.3.0...vertex-sdk-v0.3.1](https://github.com/anthropics/anthropic-sdk-typescript/compare/vertex-sdk-v0.3.0...vertex-sdk-v0.3.1)

### Chores

* **deps:** remove unused dependency `digest-fetch` ([#368](https://github.com/anthropics/anthropic-sdk-typescript/issues/368)) ([df1df0f](https://github.com/anthropics/anthropic-sdk-typescript/commit/df1df0f509682841c703fa1ea5062a796cfe2091))

## 0.3.0 (2024-03-19)

Full Changelog: [vertex-sdk-v0.2.2...vertex-sdk-v0.3.0](https://github.com/anthropics/anthropic-sdk-typescript/compare/vertex-sdk-v0.2.2...vertex-sdk-v0.3.0)

### Features

* **vertex:** add support for overriding Google auth ([#338](https://github.com/anthropics/anthropic-sdk-typescript/issues/338)) ([28d98c4](https://github.com/anthropics/anthropic-sdk-typescript/commit/28d98c487257a3c6b3c6d84597768d484fadb86d))
* **vertex:** the API is no longer in private beta ([#344](https://github.com/anthropics/anthropic-sdk-typescript/issues/344)) ([892127c](https://github.com/anthropics/anthropic-sdk-typescript/commit/892127cdac059eee11c1a322a5512f9250868023))

## 0.2.2 (2024-03-13)

Full Changelog: [vertex-sdk-v0.2.1...vertex-sdk-v0.2.2](https://github.com/anthropics/anthropic-sdk-typescript/compare/vertex-sdk-v0.2.1...vertex-sdk-v0.2.2)

### Documentation

* update models in Vertex examples ([#331](https://github.com/anthropics/anthropic-sdk-typescript/issues/331)) ([3d139b3](https://github.com/anthropics/anthropic-sdk-typescript/commit/3d139b374179ef5540a8e9436df06501c6ada6c5))

## 0.2.1 (2024-03-06)

Full Changelog: [vertex-sdk-v0.2.0...vertex-sdk-v0.2.1](https://github.com/anthropics/anthropic-sdk-typescript/compare/vertex-sdk-v0.2.0...vertex-sdk-v0.2.1)

### Documentation

* remove extraneous --save and yarn install instructions ([#323](https://github.com/anthropics/anthropic-sdk-typescript/issues/323)) ([775ecb9](https://github.com/anthropics/anthropic-sdk-typescript/commit/775ecb9ef3ab17e88dabc149faa0876cd6ab5f0b))

## 0.2.0 (2024-02-13)

Full Changelog: [vertex-sdk-v0.1.2...vertex-sdk-v0.2.0](https://github.com/anthropics/anthropic-sdk-typescript/compare/vertex-sdk-v0.1.2...vertex-sdk-v0.2.0)

### ⚠ BREAKING CHANGES

* **api:** the Messages API is generally available ([#287](https://github.com/anthropics/anthropic-sdk-typescript/issues/287))

### Features

* **api:** the Messages API is generally available ([#287](https://github.com/anthropics/anthropic-sdk-typescript/issues/287)) ([be0a828](https://github.com/anthropics/anthropic-sdk-typescript/commit/be0a82883cf9b1b9d2944525b86e40f2b42cea4f))

## 0.1.2 (2024-01-31)

Full Changelog: [vertex-sdk-v0.1.1...vertex-sdk-v0.1.2](https://github.com/anthropics/anthropic-sdk-typescript/compare/vertex-sdk-v0.1.1...vertex-sdk-v0.1.2)

### Chores

* release main ([e77e068](https://github.com/anthropics/anthropic-sdk-typescript/commit/e77e0683769ae18084ecda178fb9eb85fc47eb4a))

## 0.1.1 (2024-01-25)

Full Changelog: [vertex-sdk-v0.1.0...vertex-sdk-v0.1.1](https://github.com/anthropics/anthropic-sdk-typescript/compare/vertex-sdk-v0.1.0...vertex-sdk-v0.1.1)

### Chores

* **internal:** don't re-export streaming type ([#267](https://github.com/anthropics/anthropic-sdk-typescript/issues/267)) ([bcae5a9](https://github.com/anthropics/anthropic-sdk-typescript/commit/bcae5a95078dfe091d01823cd38cf3c63d28026d))
* **internal:** update release-please config ([#269](https://github.com/anthropics/anthropic-sdk-typescript/issues/269)) ([80952e6](https://github.com/anthropics/anthropic-sdk-typescript/commit/80952e6ff6aea24ade9ea45dcbe8bb61da385304))

## 0.1.0 (2024-01-23)

Full Changelog: [vertex-sdk-v0.0.1...vertex-sdk-v0.1.0](https://github.com/anthropics/anthropic-sdk-typescript/compare/vertex-sdk-v0.0.1...vertex-sdk-v0.1.0)

### Features

* **vertex:** add support for Google Vertex AI ([#265](https://github.com/anthropics/anthropic-sdk-typescript/issues/265)) ([9a0410d](https://github.com/anthropics/anthropic-sdk-typescript/commit/9a0410d4e870d796b7def0a6a241e9d409e97886))
