# <img src=".github/logo.svg" alt="" width="32"> Anthropic SDK for Google Vertex

[![NPM version](https://img.shields.io/npm/v/@anthropic-ai/vertex-sdk.svg?color=blue)](https://npmjs.org/package/@anthropic-ai/vertex-sdk)

This library provides convenient access to the Claude API via Google Vertex AI. See the [documentation](https://platform.claude.com/docs/en/build-with-claude/claude-on-vertex-ai) for more details.

For the direct Claude API at api.anthropic.com, see [`@anthropic-ai/sdk`](https://github.com/anthropics/anthropic-sdk-typescript).

## Installation

```sh
npm install @anthropic-ai/vertex-sdk
```

## Usage

<!-- prettier-ignore -->
```js
import { AnthropicVertex } from '@anthropic-ai/vertex-sdk';

// Reads the region and project ID from the `CLOUD_ML_REGION` and `ANTHROPIC_VERTEX_PROJECT_ID` environment variables.
// Credentials are resolved through the standard `google-auth-library` flow.
const client = new AnthropicVertex();

async function main() {
  const result = await client.messages.create({
    messages: [
      {
        role: 'user',
        content: 'Hey Claude!',
      },
    ],
    model: 'claude-sonnet-5-6',
    max_tokens: 300,
  });
  console.log(JSON.stringify(result, null, 2));
}

main();
```
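
The example above prints the whole response object. If you only need the reply text, one option is to join the text blocks yourself. This is a minimal sketch, assuming the response has a `content` array of blocks where text blocks look like `{ type: 'text', text: '...' }`. The `extractText` helper and the `sample` object are hypothetical and not part of the SDK.

```js
// Hypothetical helper (not part of the SDK): joins the text blocks of a response.
function extractText(message) {
  return message.content
    .filter((block) => block.type === 'text') // skip non-text blocks such as `tool_use`
    .map((block) => block.text)
    .join('');
}

// Hand-written stand-in for a response; a real one has more fields.
const sample = {
  content: [
    { type: 'text', text: 'Hello! ' },
    { type: 'text', text: 'How can I help?' },
  ],
};

console.log(extractText(sample)); // Hello! How can I help?
```

Inside `main`, you could then log `extractText(result)` instead of the full JSON.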

This library extends the main Anthropic SDK. For more details on how to use it, see the [main SDK's README.md](https://github.com/anthropics/anthropic-sdk-typescript/tree/main#readme).

## Authentication

This library supports multiple authentication methods:

### Default authentication

If you don't pass any authentication options, the client uses the default [Google Cloud authentication flow](https://cloud.google.com/docs/authentication):

```js
import { AnthropicVertex } from '@anthropic-ai/vertex-sdk';

// Uses default authentication and environment variables
const client = new AnthropicVertex({
  region: 'global',
  projectId: 'my-project-id',
});
```
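
The region and project ID can come either from constructor options or from the `CLOUD_ML_REGION` and `ANTHROPIC_VERTEX_PROJECT_ID` environment variables. If you want to fail early with a clear message when neither is set, a small check like this may help. It is a sketch: `resolveVertexOptions` is a hypothetical helper, it assumes explicit values should win over the environment, and it may be stricter than the SDK's own handling.

```js
// Hypothetical helper (not part of the SDK).
// Assumption: explicit options take precedence over environment variables.
function resolveVertexOptions(overrides = {}, env = process.env) {
  const region = overrides.region ?? env.CLOUD_ML_REGION;
  const projectId = overrides.projectId ?? env.ANTHROPIC_VERTEX_PROJECT_ID;

  // Collect every missing setting so one error reports all of them.
  const missing = [];
  if (!region) missing.push('CLOUD_ML_REGION');
  if (!projectId) missing.push('ANTHROPIC_VERTEX_PROJECT_ID');
  if (missing.length > 0) {
    throw new Error(`Missing Vertex configuration: ${missing.join(', ')}`);
  }

  return { region, projectId };
}
```

The result can be passed straight to the constructor, for example `new AnthropicVertex(resolveVertexOptions({ region: 'global' }))`.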

### Custom GoogleAuth configuration

You can customize authentication by passing your own `GoogleAuth` instance as the `googleAuth` option, for example to load a service account key file:

```js
import { AnthropicVertex } from '@anthropic-ai/vertex-sdk';
import { GoogleAuth } from 'google-auth-library';

const client = new AnthropicVertex({
  googleAuth: new GoogleAuth({
    scopes: 'https://www.googleapis.com/auth/cloud-platform',
    keyFile: '/path/to/service-account.json',
  }),
  region: 'global',
  projectId: 'my-project-id',
});
```
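
When you authenticate with a key file, you may prefer to read the project ID from that file rather than hard-coding it. The sketch below assumes a standard service account JSON key with `type` and `project_id` fields, and that the key's project is the one you want to call Vertex AI in. `projectIdFromKey` is a hypothetical helper, not an SDK function.

```js
// Hypothetical helper (not part of the SDK): takes the key file's contents as a string.
// Assumption: the key's project is also the project used for Vertex AI requests.
function projectIdFromKey(keyJson) {
  const key = JSON.parse(keyJson);

  // Reject other credential types and keys without a project.
  if (key.type !== 'service_account' || !key.project_id) {
    throw new Error('Expected a service account key with a `project_id` field');
  }

  return key.project_id;
}
```

With `readFileSync` from `node:fs`, the option becomes `projectId: projectIdFromKey(readFileSync('/path/to/service-account.json', 'utf8'))`.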

### Pre-configured AuthClient

For advanced use cases such as [service account impersonation](https://cloud.google.com/docs/authentication/use-service-account-impersonation), you can pass a pre-configured `AuthClient` as the `authClient` option:

```js
import { AnthropicVertex } from '@anthropic-ai/vertex-sdk';
import { GoogleAuth, Impersonated } from 'google-auth-library';

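// Create an impersonated credential (top-level `await` requires an ES module)
const authClient = new Impersonated({
  // Credentials used to request tokens for the target account
  sourceClient: await new GoogleAuth().getClient(),
  // Service account to impersonate
  targetPrincipal: 'impersonated-account@projectID.iam.gserviceaccount.com',
  lifetime: 30, // token lifetime in seconds
  delegates: [],
  targetScopes: ['https://www.googleapis.com/auth/cloud-platform'],
});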

const client = new AnthropicVertex({
  authClient,
  region: 'global',
  projectId: 'my-project-id',
});
```
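
If you impersonate several accounts, you could build the `Impersonated` options in one place. This sketch assumes user-managed service accounts, whose addresses follow the `<name>@<project>.iam.gserviceaccount.com` pattern used above. The `impersonationOptions` helper and its `accountName` parameter are hypothetical.

```js
// Hypothetical helper (not part of the SDK or `google-auth-library`).
// Assumption: the target is a user-managed service account in `projectId`.
function impersonationOptions({ sourceClient, accountName, projectId, lifetime = 30 }) {
  // `lifetime` is the token lifetime in whole seconds.
  if (!Number.isInteger(lifetime) || lifetime <= 0) {
    throw new RangeError('`lifetime` must be a positive integer number of seconds');
  }

  return {
    sourceClient,
    targetPrincipal: `${accountName}@${projectId}.iam.gserviceaccount.com`,
    lifetime,
    delegates: [], // no intermediate accounts in the delegation chain
    targetScopes: ['https://www.googleapis.com/auth/cloud-platform'],
  };
}
```

The returned object is meant to be passed to `new Impersonated(...)` in place of the inline options.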

## Requirements

TypeScript >= 4.5 is supported.

The following runtimes are supported:

- Node.js 18 LTS or later ([non-EOL](https://endoflife.date/nodejs)) versions.
- Deno v1.28.0 or higher, using `import { AnthropicVertex } from "npm:@anthropic-ai/vertex-sdk"`.
- Bun 1.0 or later.
- Cloudflare Workers.
- Vercel Edge Runtime.
- Jest 28 or greater with the `"node"` environment (`"jsdom"` is not supported at this time).
- Nitro v2.6 or greater.

React Native is not supported at this time.
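
Because Jest's `"jsdom"` environment is not supported, you may want to select `"node"` explicitly. A minimal config sketch, assuming your project keeps its Jest settings in a `jest.config.mjs` file at the project root:

```js
// jest.config.mjs (assumed file name and location)
export default {
  // Run tests in Node.js rather than a simulated browser.
  testEnvironment: 'node',
};
```

If the rest of your suite needs `"jsdom"`, a `@jest-environment node` docblock at the top of a test file switches the environment for that file only.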

If you are interested in other runtime environments, please open or upvote an issue on GitHub.
